Life sciences AI adoption index

Learn your next steps for adopting AI in life sciences

AI is moving faster than most implementation playbooks. Take our AI Adoption Assessment and download the step-by-step guide to building, piloting, and scaling AI in regulated science.

Your AI adoption score

Answer nine questions covering executive commitment, data infrastructure, regulatory readiness, and more. You’ll see where your organization stands.

A roadmap to guide your journey

Based on your score, you'll get insights and next steps specific to your stage, whether you're building the foundation, running early pilots, or preparing to scale.

The Enterprise AI Transformation Guide for Life Sciences

A step-by-step playbook on AI governance, pilot selection, and scaling in regulated science, with results from FutureHouse, Garvan Institute, Bluenote, and Biomni.

In life sciences, AI errors have real consequences: a misplaced finding in a regulatory submission, a flawed protocol, a citation that doesn't hold up under review. Data is fragmented across discovery, development, and manufacturing. Frameworks like GxP, 21 CFR Part 11, and the EU AI Act set a compliance bar that most general-purpose AI deployments weren't designed to clear.

1. Lay the foundation

Build the architecture that makes AI deployments stick

Learn how to secure executive sponsorship, build cross-functional coalitions, and address scientific skepticism directly. The guide includes governance frameworks your compliance and quality teams can sign off on before the first user logs in.

2. Launch a pilot

Choose the right projects and learn rigorously from every one

Explore the use cases that work best for pilot programs, including scientific documentation, literature synthesis, and protocol analysis. Learn how to set success metrics before you go live and how to design pilots that create cross-functional momentum.

3. Scale impact

Move from isolated wins to AI across discovery, clinical, and regulatory functions

Learn how to structure centers of excellence with cross-functional representation, build upskilling programs that stick (such as hackathons, mentorship, or rotations), and govern AI as it scales.

4. Real results

Before-and-after numbers from four organizations

Each example covers the customer's challenge, what they built on Claude, and the measured outcomes across documentation time, analysis speed, and submission quality.

Keep the conversation going

On June 30, we’ll go further at The Briefing: AI for Science. Tune in for live product announcements, conversations with peers running these programs, and a look at where leading organizations are heading next.

Discuss your use cases and an AI implementation strategy that fits your regulated industry.